# srt-proxy: SRT's HTTP proxy with an external decider

`srt-proxy` (also `srt proxy`) runs SRT's HTTP proxy on its own, with no
sandboxed child. An embedding host runs the workload elsewhere (a VM, a
container, another sandbox) and points the workload's traffic at the proxy.
Every request the proxy would forward is first decided by a separate
process, the **decider**, which the host also runs. The proxy holds no
policy of its own: a request goes out only when the decider allows it.

This document covers the command line, the decider protocol (version 1),
and the security model.

## Command line

The host starts the proxy with every resource it needs already open, as
inherited file descriptors:

| Flag                                      | What it is                                                                                                                                                                                                                                                                                                                                                                               |
| ----------------------------------------- | ---------------------------------------------------------------------------------------------------------------------------------------------------------------------------------------------------------------------------------------------------------------------------------------------------------------------------------------------------------------------------------------- |
| `--listen-fd <fd>`                        | A listening socket the host bound (a unix socket in a directory only the host can reach, or a TCP socket). The proxy accepts on it.                                                                                                                                                                                                                                                      |
| `--decider-fd <fd>`                       | A bidirectional stream (a socket) to the decider.                                                                                                                                                                                                                                                                                                                                        |
| `--decider-in <fd>`, `--decider-out <fd>` | The same as a pair of pipes, decider-to-proxy and proxy-to-decider.                                                                                                                                                                                                                                                                                                                      |
| `--lifeline-fd <fd>`                      | The read end of a pipe the host holds. When it ends, the proxy shuts down.                                                                                                                                                                                                                                                                                                               |
| `--ca-fd <fd>`                            | The TLS-termination CA (PEM private key and certificate), read to EOF. Without it, every CONNECT is refused.                                                                                                                                                                                                                                                                             |
| `--strip-response-header <names...>`      | Response headers never passed back to the client (for example `set-cookie`).                                                                                                                                                                                                                                                                                                             |
| `--plaintext-header-set`                  | Let allow verdicts set headers on plain-HTTP requests. Off by default, so that a credential never travels in cleartext.                                                                                                                                                                                                                                                                  |
| `--listen <host:port>`                    | Bind a loopback address (`127.0.0.0/8`, `[::1]` or `localhost`) instead of `--listen-fd` (development and tests). Any other address, including an empty host (`:PORT`), is refused at start-up unless `--listen-any-interface` is also given; the listener has no authentication, so with that flag anything that can reach the port can use the proxy, and a warning says so on stderr. |
| `--listen-any-interface`                  | Let `--listen` bind a non-loopback address. No effect on `--listen-fd`: the host owns that socket.                                                                                                                                                                                                                                                                                       |
| `--parent-proxy <url>`                    | Send every allowed request through this `http://` or `https://` proxy, and none directly. See [Behind another proxy](#behind-another-proxy).                                                                                                                                                                                                                                             |
| `--parent-proxy-token-file <path>`        | A regular file that holds a bearer token for that proxy, which must then be `https://` or on loopback.                                                                                                                                                                                                                                                                                   |
| `--basic-credential-class <names...>`     | Credential classes that the proxy sends as HTTP Basic. Their values are the base64 of `user:password`. Every other class goes as a bearer token, except `github` to `github.com`.                                                                                                                                                                                                        |
| `--debug`                                 | Log to stderr.                                                                                                                                                                                                                                                                                                                                                                           |
| `--version`                               | Print one line on stdout, `srt-proxy <version>` (the package version, such as `1.2.3`), and exit 0. Given anywhere on the command line, it is all that happens: no other flag is read or checked, no descriptor is opened and nothing is bound. (`srt proxy --version` is answered by `srt` itself, with the version alone.)                                                             |

A typical host:

```sh
# fd 3: lifeline, fd 4: listening socket, fd 5: decider socket, fd 6: CA pipe
srt-proxy --lifeline-fd 3 --listen-fd 4 --decider-fd 5 --ca-fd 6 \
  --strip-response-header set-cookie set-cookie2
```
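
A minimal sketch of the host side, showing one way to open those four
resources and hand them over. `start_proxy` is a hypothetical helper. It
assumes a POSIX host, a `socket_path` in a directory only the host can reach,
and a PEM small enough to fit in the pipe's buffer. The descriptors keep
their numbers in the child, so the flags carry whatever numbers the host got
rather than 3 to 6.

```python
import os
import socket
import subprocess


def start_proxy(socket_path, ca_pem, command=("srt-proxy",)):
    """Hypothetical host helper: open every resource, then start the proxy."""
    listener = socket.socket(socket.AF_UNIX, socket.SOCK_STREAM)
    listener.bind(socket_path)
    listener.listen()
    decider, decider_child = socket.socketpair()
    lifeline_r, lifeline_w = os.pipe()
    ca_r, ca_w = os.pipe()

    # Assumption: the PEM fits in the pipe buffer, so this write cannot block.
    # Closing the write end gives the proxy the EOF it reads up to.
    with os.fdopen(ca_w, "wb") as ca:
        ca.write(ca_pem)

    fds = {
        "--lifeline-fd": lifeline_r,
        "--listen-fd": listener.fileno(),
        "--decider-fd": decider_child.fileno(),
        "--ca-fd": ca_r,
    }
    argv = list(command)
    for flag, fd in fds.items():
        argv += [flag, str(fd)]
    # Only these four descriptors (plus stdio) are inherited by the child.
    proc = subprocess.Popen(argv, pass_fds=tuple(fds.values()))

    # Drop the host's copies of the ends the child now owns.
    listener.close()
    decider_child.close()
    os.close(lifeline_r)
    os.close(ca_r)
    return proc, decider, lifeline_w
```

The host gives the returned `decider` socket to its decider, and closes
`lifeline_w` to shut the proxy down. The child must not inherit the
lifeline's write end, or the pipe would never end.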

`bun run build:srt-proxy` compiles a single executable (with `.env`,
`bunfig.toml`, `tsconfig.json` and `package.json` autoloading off), and
`bun run build:srt-proxy-node` builds a single-file Node bundle.

The proxy needs Node 22.12 or later (the package's `engines` floor), or
Bun 1.4 or later (1.4.4 with `--parent-proxy`). An older Bun cannot take a
handed-in listening socket and cannot terminate TLS in-process. On such a
Bun, given `--ca-fd`, the proxy refuses to start, with
`srt proxy: tlsTerminate needs Node, or Bun 1.4 or later (this is Bun <version>)`
on stderr and exit code 2. Without `--ca-fd`, on a loopback `--listen`, it
serves plain HTTP only and refuses every CONNECT.

Under Node, the two-stream form (`--decider-in`/`--decider-out`) fails at
start on pipes, anonymous or named, with
`decider unavailable: write error: read ENOTCONN` and exit code 2; hand Node
a socket pair, or use the single-descriptor `--decider-fd` form. Bun and the
compiled binary take pipes in either form.

The proxy serves the listener only after the decider's hello has arrived.
It exits when the lifeline ends, when the decider's stream ends or breaks
the protocol, or when the listener fails.

For diagnostics, setting `SRT_PROXY_REPORT_RSS_MS` to a positive integer
N makes the proxy write a line `srt-proxy rss <bytes>`, its resident set
size, to stderr every N milliseconds, for hosts that cannot read another
process's memory use.
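
A host can pick those lines out of the proxy's stderr. In this sketch,
`rss_samples` is a hypothetical helper, and it assumes each report is a whole
line with nothing before or after it.

```python
import re

# Assumption: a report is exactly "srt-proxy rss <bytes>" on its own line.
RSS_LINE = re.compile(r"srt-proxy rss (\d+)")


def rss_samples(lines):
    """Hypothetical helper: yield each reported size in bytes, skip the rest."""
    for line in lines:
        match = RSS_LINE.fullmatch(line.rstrip("\r\n"))
        if match:
            yield int(match.group(1))
```

`lines` can be any iterable of text lines, such as the `stderr` of a process
started with `stderr=subprocess.PIPE` and `text=True`.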

The proxy itself refuses `TRACE` and `TRACK` requests with `405` (deny code
`method_refused`), on plain HTTP and inside a terminated tunnel, without
asking the decider: their response echoes the request, which would return a
decider-supplied credential to the client. In practice a `TRACK` request does
not get that far. The HTTP parsers of Node and of Bun 1.4 reject it as an
unknown method and answer `400` with no deny code before any proxy code runs
(under Bun 1.3 the connection is closed without an answer). The `405` is
therefore what a `TRACE` gets, and what a `TRACK` would get on a runtime
whose parser let it through.

A `need_body` for a `GET`, `HEAD` or `OPTIONS` request that carries a body (a
non-zero `Content-Length`, or any chunked content) is refused with `403`
(deny code `bodyless_method_body`), and nothing is sent upstream. Those
methods are judged without their body, so the proxy will not show the decider
an empty one and then forward the real one.
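
A decider can check for that case before it asks for a body. This sketch
assumes that `content-length` and `transfer-encoding` appear in the `req`
frame's `headers`; `can_ask_for_body` is a hypothetical helper.

```python
BODYLESS_METHODS = {"GET", "HEAD", "OPTIONS"}


def can_ask_for_body(req):
    """Hypothetical helper: False when a need_body would end in a 403."""
    if req["method"] not in BODYLESS_METHODS:
        return True
    # Assumption: the framing headers are visible in the req frame.
    headers = req["headers"]
    chunked = "transfer-encoding" in headers
    sized = any(int(v) != 0 for v in headers.get("content-length", []))
    return not (chunked or sized)
```

Never sending `need_body` for these three methods is simpler, and does not
rely on that assumption.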

### Behind another proxy

With `--parent-proxy`, each allowed request leaves in a CONNECT tunnel
through that proxy, after the decider's header edits and credential are
applied.

- **Nothing goes around it.** There is no fallback when the parent is down,
  `NO_PROXY` is ignored, and plain HTTP is refused.
- **The parent must block private addresses.** It is given the host's name,
  which srt-proxy does not resolve or check.
- **Certificates are verified on both hops.** `NODE_EXTRA_CA_CERTS` must hold
  any private authority that the parent uses, for its listener or to decrypt
  traffic. A parent that decrypts sees the decider's credentials.
- **The token can be renewed.** It is read from its file for each tunnel, and
  sent only to the parent, as `Proxy-Authorization: Bearer`. The file cannot
  be a pipe. Renew the token by renaming a new file over the old one, since a
  request that reads a half-written file fails. A bad file at start gets a
  warning on stderr, and requests fail with a 502 until it holds a token.
- **The client is told of a refusal.** The response quotes the parent's
  status line, both in its own status line and in its body.
- **A silent host is given up on.** A request gets a 502 when its host takes
  more than 30 seconds to finish the TLS handshake in an open tunnel.
- **It needs `--ca-fd`.** Without it, every request would be refused, so the
  proxy does not start.
- **On Bun it needs 1.4.4 or later**, which for a compiled executable is the
  Bun that built it. Under an older one the proxy refuses to start with this
  flag, with exit code 2.
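
Renewing the token by rename might look like this sketch. `renew_token` is a
hypothetical helper. It assumes that the file holds the bare token, and that
the proxy runs as the user that writes it.

```python
import os
import tempfile


def renew_token(path, token):
    """Hypothetical helper: replace the token file in one step."""
    # The same directory keeps the rename on one filesystem.
    directory = os.path.dirname(os.path.abspath(path))
    # mkstemp creates the file readable and writable by its owner only.
    # Assumption: the proxy runs as that owner.
    fd, temp = tempfile.mkstemp(dir=directory)
    try:
        with os.fdopen(fd, "w", encoding="ascii") as new_file:
            new_file.write(token)  # assumption: the bare token, no newline
            new_file.flush()
            os.fsync(new_file.fileno())
        os.replace(temp, path)
    except BaseException:
        os.unlink(temp)
        raise
```

On POSIX the rename is atomic, so a tunnel that opens the file reads either
the old token or the new one.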

## Decider protocol, version 1

### Framing

Each message is a **frame**: a 4-byte big-endian length, then exactly that
many bytes of one UTF-8 JSON object. The object's `t` field names the
message. Every frame is at most 1 MiB except `body`: it carries up to 32 MiB
of request body as base64 in one frame, so it can reach 44 739 302 bytes
(about 42.7 MiB).
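
A minimal sketch of the framing from the decider's side; the function names
are hypothetical.

```python
import json
import struct

MIB = 1 << 20
MAX_BODY_FRAME = 44_739_302  # the largest body frame, in bytes


def encode_frame(message):
    """Hypothetical helper: 4-byte big-endian length, then UTF-8 JSON."""
    text = json.dumps(message, separators=(",", ":"), ensure_ascii=False)
    payload = text.encode("utf-8")
    if len(payload) > MIB:  # a decider never sends a body frame
        raise ValueError("frame too large")
    return struct.pack(">I", len(payload)) + payload


def read_exact(stream, count):
    """Read exactly count bytes, looping over short reads."""
    data = bytearray()
    while len(data) < count:
        chunk = stream.read(count - len(data))
        if not chunk:
            raise EOFError("stream ended")
        data += chunk
    return bytes(data)


def read_frame(stream):
    """Hypothetical helper: read one frame from a binary file-like stream."""
    (length,) = struct.unpack(">I", read_exact(stream, 4))
    if length > MAX_BODY_FRAME:  # refuse before reading the payload
        raise ValueError("frame too large")
    message = json.loads(read_exact(stream, length).decode("utf-8"))
    if not isinstance(message, dict):
        raise ValueError("not a JSON object")
    if length > MIB and message.get("t") != "body":
        raise ValueError("only a body frame may pass 1 MiB")
    return message
```

On a socket, `sock.makefile("rb")` gives a suitable `stream`.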

Frames are read strictly. Any of these breaks the protocol:

- bytes that are not UTF-8, or a string with a lone surrogate;
- anything but a single JSON object;
- a `null` anywhere, or a duplicate key;
- a field the message does not have;
- an optional field sent empty (`false`, `""`, `{}` or `[]`): optional
  fields are left out instead;
- a header name that is not a lower-case token;
- a control character (other than tab, and including C1 controls) in a
  header value or a reason.
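
A default JSON parser may accept several of these, such as duplicate keys and
escaped lone surrogates. This sketch applies the rules to the frames a decider
reads. `parse_strict` is hypothetical, the split into required and optional
fields is inferred from this document's examples, and field types are not
checked.

```python
import json
import re

# Assumption: (required, optional) fields, inferred from the examples.
SCHEMAS = {
    "hello": ({"t", "proto"}, set()),
    "req": (
        {"t", "id", "method", "host", "port", "path", "headers"},
        {"hostHeader", "sni", "query"},
    ),
    "body": ({"t", "id", "data"}, {"cut"}),
}
HEADER_NAME = re.compile(r"[a-z0-9!#$%&'*+.^_`|~-]+")  # lower-case token
CONTROL = re.compile(r"[\x00-\x08\x0a-\x1f\x7f-\x9f]")  # all but tab


def unique_keys(pairs):
    result = dict(pairs)
    if len(result) != len(pairs):
        raise ValueError("duplicate key")
    return result


def not_json(name):
    raise ValueError(f"{name} is not JSON")


def check_values(value):
    """Refuse null and lone surrogates at any depth."""
    if value is None:
        raise ValueError("null")
    if isinstance(value, str):
        value.encode("utf-8")  # a lone surrogate cannot be encoded
    elif isinstance(value, list):
        for item in value:
            check_values(item)
    elif isinstance(value, dict):
        for key, item in value.items():
            check_values(key)
            check_values(item)


def parse_strict(payload):
    """Hypothetical helper: raise ValueError on a protocol violation."""
    message = json.loads(
        payload.decode("utf-8"),
        object_pairs_hook=unique_keys,
        parse_constant=not_json,  # NaN and Infinity
    )
    if not isinstance(message, dict):
        raise ValueError("not a JSON object")
    check_values(message)
    kind = message.get("t")
    if not isinstance(kind, str) or kind not in SCHEMAS:
        raise ValueError("unknown message")
    required, optional = SCHEMAS[kind]
    if not required <= message.keys() <= required | optional:
        raise ValueError("missing or unknown field")
    for name in optional & message.keys():
        if message[name] is False or message[name] in ("", {}, []):
            raise ValueError(f"empty optional field {name}")
    for name, values in message.get("headers", {}).items():
        if not HEADER_NAME.fullmatch(name):
            raise ValueError("bad header name")
        if any(CONTROL.search(value) for value in values):
            raise ValueError("control character in a header value")
    return message
```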

### Hello

The proxy speaks first, with exactly:

```json
{ "t": "hello", "proto": 1 }
```

The decider answers with the same version and the egress lists the proxy
holds requests to:

```json
{
  "t": "hello",
  "proto": 1,
  "allowedDomains": ["api.example.com", "*.example.org"],
  "deniedDomains": []
}
```

List entries are lower-case DNS names, `*.` wildcards of two labels or
more, or IP literals, each with an optional `:port`. A CONNECT or request to
a host outside `allowedDomains`, or in `deniedDomains`, is refused with 403
without asking the decider. The hello carries nothing else.
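
To illustrate how the two lists might combine, here is a rough model of the
check, not the proxy's own matcher. It assumes that an entry with no port
matches any port, and that a wildcard matches subdomains at any depth but not
the bare domain. IPv6 literals are left out, and both functions are
hypothetical.

```python
def entry_matches(entry, host, port):
    """Hypothetical: does one list entry cover this host and port?"""
    name, colon, entry_port = entry.partition(":")  # IPv6 is not handled
    if colon and int(entry_port) != port:
        return False
    if name.startswith("*."):
        # Assumption: any depth of subdomain, but not the bare domain.
        return host.endswith(name[1:])
    return host == name


def host_allowed(hello, host, port):
    """Hypothetical: a denied entry wins over an allowed one."""
    if any(entry_matches(e, host, port) for e in hello["deniedDomains"]):
        return False
    return any(entry_matches(e, host, port) for e in hello["allowedDomains"])
```

Passing this check only means that the decider is asked; the request still
needs an allow.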

### Requests and verdicts

For each request the proxy sends a `req` and waits for a verdict. Request
ids start at 1 and strictly increase.

```json
{
  "t": "req",
  "id": 7,
  "method": "POST",
  "host": "api.example.com",
  "port": 443,
  "hostHeader": "api.example.com",
  "sni": "api.example.com",
  "path": "/v1/things",
  "query": "limit=10",
  "headers": { "content-type": ["application/json"], "accept": ["*/*"] }
}
```

- `host` and `port` are the CONNECT target (or the absolute URI's, on the
  plain path). They are canonical: lower-case, with no trailing dot.
- `hostHeader` and `sni` are present when the client sent them. A request
  frame carries `sni` only for a request inside a terminated tunnel whose
  client sent a server name; the field is left out, never sent empty. A
  frame without `sni` is either a plain-HTTP request or a TLS request whose
  client sent no server name (one that connected by IP address, for
  example). The frame has no scheme field, so only `port` can tell the two
  apart: a missing `sni` is not proof of plain HTTP.
- `path` and `query` are the request target **as the client spelled it**:
  dot segments and percent escapes are not resolved. A decider that matches
  paths exactly therefore refuses an unusual spelling of an allowed path.
  One that matches by prefix has to refuse dot segments (`..`, `%2e%2e`)
  itself: `/public/../admin` begins with `/public/`, and the upstream may
  resolve it to `/admin`. `query` is left out when there is none.
- `headers` maps each lower-case header name to its values, in order. `Host`
  is not among them: it travels in `hostHeader`.
- An allow that sets headers on a plain-HTTP request (one not read inside a
  TLS-terminated tunnel) is refused: the client gets 403 with
  `X-Deny-Reason: plaintext_header_set` and nothing is sent upstream, so a
  credential never travels in cleartext and a request never goes out without
  a header its allow relied on. Allow such a request without setting headers,
  or start the proxy with `--plaintext-header-set`.
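
A decider that matches `path` by prefix could guard against dot segments as
in this sketch. `under_prefix` is a hypothetical helper. Refusing encoded
slashes, backslashes, double encoding and `..;` as well is a cautious
assumption about what some upstreams resolve, not a rule of the protocol.

```python
from urllib.parse import unquote


def under_prefix(path, prefix):
    """Hypothetical helper: prefix match that refuses traversal spellings."""
    decoded = unquote(path)
    # Assumption: an upstream may decode twice or treat "\" as a separator.
    if "%" in decoded or "\\" in decoded:
        return False
    if decoded.count("/") != path.count("/"):  # an encoded slash (%2f)
        return False
    for segment in decoded.split("/"):
        # Ignore ";params", so that "..;x" counts as "..".
        if segment.split(";", 1)[0] in (".", ".."):
            return False
    return path.startswith(prefix)
```

The final comparison uses the raw `path`, so an escaped spelling of the
prefix itself is refused too.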

The decider answers with one of:

```json
{"t":"verdict","id":7,"action":"allow",
 "setHeaders":{"x-tenant":["a"]},"removeHeaders":["x-api-key"],
 "cred":"api","credential":"<1-8 KiB of printable ASCII, no spaces>"}
{"t":"verdict","id":7,"action":"deny","status":451,"reason":"not here"}
{"t":"verdict","id":7,"action":"need_body","max":1048576}
```

- **allow**: forward the request, after removing `removeHeaders` and setting
  `setHeaders`. Names match case-insensitively, with `-`, `_` and `.` treated
  as the same character, so every spelling the client sent is removed. An
  allow may not set or remove a framing header (`host`, `content-length`,
  `transfer-encoding`, `connection`, `upgrade`, `te`, `trailer`,
  `keep-alive`, `proxy-connection`), and may not set a credential header
  except through `cred` and `credential`.
- **cred / credential**: a credential for this one request. `cred` names its
  class and `credential` carries the value; both or neither. Every
  credential header the client sent (`authorization`, `proxy-authorization`,
  `cookie`, `x-api-key`, in any spelling) is removed first. The value then
  goes as `Authorization: Bearer <value>`. A class named in
  `--basic-credential-class` goes as `Authorization: Basic <value>` instead,
  and its value is the base64 of `user:password`. A value of class `github`
  for `github.com` goes as HTTP Basic with the user `x-access-token`.
- **deny**: answer the client with `status` (400 to 599) and the optional
  `reason`. Nothing is dialled.
- **need_body**: the decider wants the request body before deciding. The
  proxy sends up to `max` bytes (1 byte to 32 MiB):

  ```json
  { "t": "body", "id": 7, "data": "<base64>", "cut": true }
  ```

  `cut` is present when the body was longer than `max`. The decider then
  answers with an allow or a deny. A request gets one `need_body`; a second
  breaks the protocol. While the proxy is reading the body, the decider may
  end the request with a deny, and nothing else.
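
A minimal sketch of a decision function that uses all three verdicts. The
policy is hypothetical (one route, JSON bodies up to 64 KiB, the status codes
and reasons), as are the function names. It places the credential only when
`sni` is present, since only a request inside a terminated tunnel carries it.

```python
import base64
import json


def verdict(request_id, action, **fields):
    return {"t": "verdict", "id": request_id, "action": action, **fields}


def decide(frame, token):
    """Hypothetical policy: map one req or body frame to one verdict."""
    rid = frame["id"]
    if frame["t"] == "body":
        # Second round: only an allow or a deny is valid here.
        if frame.get("cut"):
            return verdict(rid, "deny", status=413, reason="body too large")
        try:
            json.loads(base64.b64decode(frame.get("data", ""), validate=True))
        except ValueError:
            return verdict(rid, "deny", status=400, reason="body is not JSON")
        return verdict(rid, "allow", cred="api", credential=token)

    route = (frame["host"], frame["path"])  # an exact match on the path
    if "sni" not in frame or route != ("api.example.com", "/v1/things"):
        return verdict(rid, "deny", status=403, reason="not allowed")
    if frame["method"] == "GET":
        return verdict(rid, "allow", cred="api", credential=token)
    if frame["method"] == "POST":
        return verdict(rid, "need_body", max=64 * 1024)
    return verdict(rid, "deny", status=405, reason="method not allowed")
```

This policy needs no state because a single route asks for a body. The `body`
frame carries only the id, so a decider with several such routes has to
remember each `req` until its body arrives.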

### Limits

The proxy never sends a request the decider could not read. A request past
these limits is answered 400 (`X-Deny-Reason: bad_request`) without asking:

| Item                                                           | Limit  |
| -------------------------------------------------------------- | ------ |
| Header values (Host apart; a name with no value counts as one) | 190    |
| Header names and values                                        | 64 KiB |
| `host`, `hostHeader`, `sni`, `path`, each                      | 8 KiB  |
| The whole `req` frame                                          | 1 MiB  |

The two header limits also apply to an allow's `setHeaders`. An allow's
`removeHeaders` is at most 190 names and 64 KiB, and a reason is at most
1 KiB. A verdict past any limit breaks the protocol. Sizes are counted in
UTF-8 bytes.
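
Since one oversized verdict ends the link for every request, a decider may
want to check its own output first. Both helpers in this sketch are
hypothetical.

```python
MAX_VALUES, MAX_HEADER_BYTES, MAX_REASON_BYTES = 190, 64 * 1024, 1024


def size(text):
    return len(text.encode("utf-8"))


def within_limits(verdict):
    """Hypothetical helper: True when the verdict respects the size limits."""
    count = total = 0
    for name, values in verdict.get("setHeaders", {}).items():
        slots = max(1, len(values))  # a name with no value counts as one
        count += slots
        total += size(name) + sum(map(size, values))
    removed = verdict.get("removeHeaders", [])
    return (
        count <= MAX_VALUES
        and total <= MAX_HEADER_BYTES
        and len(removed) <= MAX_VALUES
        and sum(map(size, removed)) <= MAX_HEADER_BYTES
        and size(verdict.get("reason", "")) <= MAX_REASON_BYTES
    )


def clip_reason(reason):
    """Hypothetical helper: cut to 1 KiB, dropping a split final character."""
    clipped = reason.encode("utf-8")[:MAX_REASON_BYTES]
    return clipped.decode("utf-8", "ignore")
```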

### Timeouts and failure

**Fail closed.** A request is forwarded only if a well-formed allow for its
id arrives in time. Everything else refuses it.

- **One timer, the proxy's.** The proxy waits 5 seconds for each verdict,
  then answers the client 503 (`X-Deny-Reason: decider_unavailable`). A late
  verdict for that id is dropped without effect.
- **A protocol violation, in either direction, kills the link.** That covers
  a malformed frame, a verdict for an id nothing waits on (other than a late
  one, which is dropped), and a second `need_body`. Every pending and later
  request is answered 503, and the proxy shuts down.
- **The decider dying** (its stream ends) is handled the same way: pending
  requests get 503, and the proxy exits. It never forwards a request with
  no decider.
- Ids more than 4096 below the newest are forgotten, and late messages for
  them are dropped.
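
The protocol needs no timer in the decider, but one that consults something
slow may prefer to send its own deny before the proxy's 5 seconds run out.
In this sketch, `policy` is a hypothetical coroutine function that returns a
verdict, and the 4-second budget, statuses and reasons are assumptions.

```python
import asyncio

BUDGET_SECONDS = 4.0  # assumption: leaves a margin under the proxy's 5 s


def deny(request_id, status, reason):
    return {"t": "verdict", "id": request_id, "action": "deny",
            "status": status, "reason": reason}


async def verdict_in_time(req, policy, budget=BUDGET_SECONDS):
    """Hypothetical wrapper: one verdict per call, and a deny on any failure."""
    try:
        # On timeout, wait_for cancels the policy coroutine.
        return await asyncio.wait_for(policy(req), budget)
    except asyncio.TimeoutError:
        return deny(req["id"], 503, "policy timed out")
    except Exception:
        return deny(req["id"], 500, "policy failed")
```

Turning an exception into a deny keeps one failed lookup from killing the
decider, which would take the proxy down with it.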

### Refusal codes

After a refusal that it generates itself, the proxy closes the client
connection once the response is written, although that response still carries
`Connection: keep-alive`. A client should not reuse the connection after a
response with `X-Deny-Reason`, even though the connection may stay open after
some refusals, such as `tunnel_required` and the parent proxy's own.

In proxy-only mode (the mode this document describes), every refusal the
proxy answers itself carries `X-Deny-Reason`:

| Code                   | Status        | When                                                                                                                               |
| ---------------------- | ------------- | ---------------------------------------------------------------------------------------------------------------------------------- |
| `host_not_allowed`     | 403           | A CONNECT or request to a host outside the decider's lists, or one that the parent proxy answered with `403 unlisted`.             |
| `decider`              | the decider's | The decider denied the request.                                                                                                    |
| `decider_unavailable`  | 503           | No verdict in time, or the decider is gone.                                                                                        |
| `bad_request`          | 400           | A request the decider cannot be asked about, a malformed request target, an HTTP/1.1 request without Host, or a head past 2 MiB.   |
| `misdirected`          | 421           | The Host header, the TLS server name or an absolute-form authority does not name the target, or the server name could not be read. |
| `opaque_tunnel`        | 403           | A CONNECT that would not be TLS-terminated (proxy-only mode refuses opaque tunnels).                                               |
| `plaintext_header_set` | 403           | The decider allowed a plain-HTTP request with header sets and `--plaintext-header-set` is off.                                     |
| `bodyless_method_body` | 403           | The decider asked for the body of a `GET`, `HEAD` or `OPTIONS` request that has one.                                               |
| `address_not_allowed`  | 403           | The target resolves only to addresses the proxy may not dial.                                                                      |
| `parent_refused`       | 403           | The parent proxy answered the CONNECT with 407 or any other 403.                                                                   |
| `parent_unavailable`   | 502           | The tunnel did not open for another reason, or failed before a response. The request may have been sent.                           |
| `tunnel_required`      | 403           | With `--parent-proxy`, a request sent without a CONNECT, whatever its method.                                                      |
| `too_many_tunnels`     | 503           | More TLS-terminated tunnels than the limit are open.                                                                               |
| `method_refused`       | 405           | A `TRACE` or `TRACK` request, on plain HTTP or inside a terminated tunnel. The decider is not asked.                               |
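
One way a client might act on these codes is sketched here. `after_response`
and its retry policy are hypothetical, and it assumes that the upstream does
not send `X-Deny-Reason` itself.

```python
IDEMPOTENT = {"GET", "HEAD", "OPTIONS", "PUT", "DELETE"}
# Refusals that may be transient and for which nothing was forwarded.
NOT_FORWARDED = {"decider_unavailable", "too_many_tunnels"}


def after_response(method, headers):
    """Hypothetical helper: return (may reuse connection, may retry)."""
    lowered = {name.lower(): value for name, value in headers.items()}
    code = lowered.get("x-deny-reason")
    if code is None:
        return True, False  # not a refusal: ordinary HTTP rules apply
    # Assumed policy: after parent_unavailable the request may have been
    # sent, so only an idempotent method is repeated.
    retry = code in NOT_FORWARDED or (
        code == "parent_unavailable" and method in IDEMPOTENT
    )
    return False, retry
```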

## Security model

### Nothing another local process can reach

The proxy accepts only on the socket the host handed in (or, in development
and tests, on the `--listen` address). TLS termination opens nothing else: a
CONNECT tunnel's TLS runs in the proxy's process, on the tunnel's own socket,
and the decrypted connection goes to an HTTP server that never listens. No
other process on the host can connect to a tunnel or reach its decider,
credentials or TLS state.

### Nothing is dialled before a verdict

The proxy resolves and connects to an upstream only after an allow. A
denied, refused, timed-out or malformed request causes no DNS query and no
outbound connection. Before dialling an allowed hostname, the proxy resolves
it once and drops loopback, link-local and metadata addresses, this host's
own addresses, and the private ranges (`10/8`, `172.16/12`, `192.168/16`,
`100.64/10`, `fc00::/7`). It then dials the address that passed the check,
so a second DNS answer cannot redirect the connection. With
`--parent-proxy`, that check is the parent's.
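
The resolve-once pattern can be sketched as follows; this is a model of the
check, not the proxy's code, and both functions are hypothetical. It covers
metadata addresses only where they fall in a listed range (as
`169.254.169.254` does). Unwrapping IPv4-mapped addresses, dropping the
unspecified address and the 10-second timeout are additions of the sketch.

```python
import ipaddress
import socket

PRIVATE = [
    ipaddress.ip_network(net)
    for net in ("10.0.0.0/8", "172.16.0.0/12", "192.168.0.0/16",
                "100.64.0.0/10", "fc00::/7")
]


def may_dial(address, own_addresses=()):
    """Hypothetical: False for any address the proxy should not reach."""
    ip = ipaddress.ip_address(address)
    # Assumption: ::ffff:a.b.c.d is judged as the IPv4 address inside it.
    if ip.version == 6 and ip.ipv4_mapped:
        ip = ip.ipv4_mapped
    if ip.is_loopback or ip.is_link_local or ip.is_unspecified:
        return False
    if any(ip == ipaddress.ip_address(own) for own in own_addresses):
        return False
    return not any(ip in net for net in PRIVATE)


def dial(host, port, own_addresses=()):
    """Hypothetical: resolve once, then connect to the checked address."""
    for *_, sockaddr in socket.getaddrinfo(host, port, type=socket.SOCK_STREAM):
        if may_dial(sockaddr[0], own_addresses):
            # Connect by address, so the name is not looked up again.
            return socket.create_connection((sockaddr[0], port), timeout=10)
    raise PermissionError("address_not_allowed")
```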

### What the client cannot do

- **No opaque tunnels**: every CONNECT is TLS-terminated, so the decider
  sees every request.
- **Names are pinned**: the Host header and the TLS server name must name
  the CONNECT target.
- **Spellings are refused, not normalized**: non-ASCII hosts and unusual
  request targets are refused before the decider is asked. Dot segments and
  percent escapes in a path do reach the decider, unresolved.
- **Clean requests upstream**: hop-by-hop headers (in any spelling) and
  request trailers never reach the upstream.
- **Credential headers are replaced**: when the decider places a credential,
  the client's own credential headers are removed first.
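
A rough model of how an allow's header edits and credential combine, built
from the rules in [Requests and verdicts](#requests-and-verdicts). `fold` and
`apply_allow` are hypothetical. The sketch assumes that setting a header also
removes the client's other spellings of it, and that
`--basic-credential-class` is consulted before the `github` rule.

```python
import base64
import re

CREDENTIAL_HEADERS = {"authorization", "proxy-authorization", "cookie", "x-api-key"}


def fold(name):
    """Hypothetical: lower-case, with "-", "_" and "." as the same character."""
    return re.sub(r"[_.]", "-", name.lower())


def apply_allow(host, headers, allow, basic_classes=()):
    """Hypothetical model: return the headers after the allow's edits."""
    sets = allow.get("setHeaders", {})
    drop = {fold(name) for name in allow.get("removeHeaders", [])}
    drop |= {fold(name) for name in sets}  # assumption: a set replaces all spellings
    if "cred" in allow:
        drop |= CREDENTIAL_HEADERS
    result = {n: v for n, v in headers.items() if fold(n) not in drop}
    result.update(sets)

    if "cred" in allow:
        cred, value = allow["cred"], allow["credential"]
        if cred in basic_classes:  # assumption: checked before the github rule
            authorization = f"Basic {value}"  # already base64 of user:password
        elif cred == "github" and host == "github.com":
            pair = f"x-access-token:{value}".encode("ascii")
            authorization = "Basic " + base64.b64encode(pair).decode("ascii")
        else:
            authorization = f"Bearer {value}"
        result["authorization"] = [authorization]
    return result
```

Folding names is what stops a client from keeping its own key alive as
`x_api_key` beside the credential the decider placed.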

### Limits and backpressure

The memory and CPU a client can make the proxy spend are bounded by the
limits below, and so is the time a tunnel holds its slot with no request
moving on it. A plain connection has no request-head deadline and no idle
deadline, so a client can hold one open indefinitely by sending nothing or
half a request head; plain connections are not capped in number. The proxy
serves a single sandboxed client, so a client that exhausts its slots denies
service only to itself.

| Resource                                                           | Limit                                                                                                       |
| ------------------------------------------------------------------ | ----------------------------------------------------------------------------------------------------------- |
| TLS-terminated tunnels at once                                     | 256; past it, the CONNECT gets 503 instead of 200                                                           |
| Time to finish a tunnel's TLS handshake                            | 10 s after the CONNECT; then the tunnel is closed and its slot freed                                        |
| A tunnel with no request on it and nothing queued for its client   | closed 10 s after its ClientHello, or 6 s after its last response (`Keep-Alive: timeout=5` plus 1 s)        |
| A request not fully received or held back, or an unread response   | the tunnel is closed 300 to 360 s after anything last moved. A complete request may wait for its response   |
| Request head                                                       | 2 MiB                                                                                                       |
| Request body the decider sees (`need_body`)                        | `max`, at most 32 MiB                                                                                       |
| Request bodies held for the decider at once                        | 64 MiB, counting each at its Content-Length or else at `max`; past it, 503 `decider_unavailable`            |
| Frames written to the decider and not yet read by it               | About 117 MiB; past it the decider counts as dead                                                           |
| Buffered request bodies and response queues across all connections | 256 MiB together                                                                                            |
| Per connection                                                     | 1 MiB queued for the client; under Bun, 4 MiB of request body (Node's own backpressure bounds it otherwise) |
| Leaf certificates                                                  | the 256 most recently used names; all share one key, so a new name costs a signature, not a key generation  |

These are fixed in srt-proxy. SRT's full sandbox mode sets the tunnel cap and
the handshake deadline with `network.tlsTerminate.maxTunnels` and
`handshakeTimeoutMs` (see the [README](../README.md#tls-termination)).

A slow upstream holds back the client's upload, and a slow client holds back
the upstream's response, rather than the proxy buffering either. Bun's HTTP
server, on a handed-in connection, keeps reading a paused request and reports
room to write while its socket's queue grows, so under Bun the proxy pauses
the socket and watches the queue itself.

Known limitation: a `body` frame is not chunked. One frame carries the whole
body, up to the largest `max` of 32 MiB (about 43 MiB as base64), and the
proxy holds the body and its frame until the decider has read it, which is
why the bodies held at once are bounded. A `need_body` that would take them
past that budget is refused (`503`, `decider_unavailable`), not queued.
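
The budget makes the choice of `max` matter. This sketch models the
accounting; `BodyBudget` is hypothetical, and it takes the table's rule
literally, assuming no special case for a Content-Length larger than `max`.

```python
MIB = 1 << 20


class BodyBudget:
    """Hypothetical model of the 64 MiB held for the decider at once."""

    def __init__(self, limit=64 * MIB):
        self.limit = limit
        self.held = 0

    def reserve(self, max_bytes, content_length=None):
        """Return the bytes charged, or None when the request is refused."""
        # Assumption: Content-Length when known, otherwise max, as written.
        charge = max_bytes if content_length is None else content_length
        if self.held + charge > self.limit:
            return None  # 503 decider_unavailable; nothing is queued
        self.held += charge
        return charge

    def release(self, charge):
        self.held -= charge
```

Under this model, two chunked uploads with `max` at 32 MiB fill the budget
and a third is refused, while a `max` of 1 MiB leaves room for 64 of them.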

### When the decider dies

Pending requests get 503, and the proxy exits. The host notices through the
proxy's exit, and through its own end of the lifeline and decider streams.
